# Elicitation
Source: https://modelcontextprotocol.io/specification/2026-07-28/client/elicitation

The Model Context Protocol (MCP) provides a standardized way for servers to request additional
information from users through the client during interactions. This flow allows clients to
maintain control over user interactions and data sharing while enabling servers to gather
necessary information dynamically.

Elicitation supports two modes:

* **Form mode**: Servers can request structured data from users with JSON schemas to validate responses
* **URL mode**: Servers can direct users to external URLs for sensitive interactions that must *not* pass through the MCP client

## User Interaction Model

Elicitation in MCP allows servers to implement interactive workflows by enabling user input
requests to occur *nested* inside other MCP server features.

Implementations are free to expose elicitation through any interface pattern that suits
their needs; the protocol itself does not mandate any specific user interaction
model.

> [!WARNING]
>
> For trust & safety and security:
>
> * Servers **MUST NOT** use form mode elicitation to request sensitive information such as
>   passwords, API keys, access tokens, or payment credentials
> * Servers **MUST** use [URL mode](#url-mode-elicitation-requests) for interactions involving
>   such sensitive information
>
> "Sensitive information" in this context refers to secrets and credentials that grant access or
> authorize transactions. General contact or profile information (such as a name, email address,
> or username) is not categorically prohibited; whether to request such data via form mode is at
> the discretion of the server and subject to the user's ability to review and decline.
>
> MCP clients **MUST**:
>
> * Provide UI that makes it clear which server is requesting information
> * Respect user privacy and provide clear decline and cancel options
> * For form mode, allow users to review and modify their responses before sending
> * For URL mode, clearly display the target domain/host and gather user consent before navigation to the target URL

## Capabilities

Clients that support elicitation **MUST** declare the `elicitation` capability in
`_meta.io.modelcontextprotocol/clientCapabilities` on each request:

```json theme={null}
{
  "_meta": {
    "io.modelcontextprotocol/clientCapabilities": {
      "elicitation": {
        "form": {},
        "url": {}
      }
    }
  }
}
```

For backwards compatibility, an empty `elicitation` capability object is equivalent to declaring support for `form` mode only:

```jsonc theme={null}
{
  "_meta": {
    "io.modelcontextprotocol/clientCapabilities": {
      "elicitation": {}, // Equivalent to { "form": {} }
    },
  },
}
```

Clients declaring the `elicitation` capability **MUST** support at least one mode (`form` or `url`).

Servers **MUST NOT** send elicitation requests with modes that are not supported by the client.
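
The following non-normative sketch shows one way a server could work out which modes it may use for a given request. It assumes `_meta` has already been parsed into a dictionary; the helper name `supported_elicitation_modes` is hypothetical.

```python
from typing import Any

CAPABILITIES_KEY = "io.modelcontextprotocol/clientCapabilities"


def supported_elicitation_modes(meta: dict[str, Any]) -> set[str]:
    """Hypothetical helper: return the modes the client declared in `_meta`."""
    elicitation = meta.get(CAPABILITIES_KEY, {}).get("elicitation")
    if elicitation is None:
        # Capability absent: the client does not support elicitation at all.
        return set()
    if not elicitation:
        # Empty object: equivalent to { "form": {} } for backwards compatibility.
        return {"form"}
    return {mode for mode in ("form", "url") if mode in elicitation}
```

An absent capability and an empty one mean different things, so the sketch tests for `None` before testing for emptiness.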

## Protocol Messages

### Elicitation Requests

Servers **MAY** request information from a user while processing a client request by sending an [`InputRequiredResult`](/specification/2026-07-28/basic/patterns/mrtr#inputrequiredresult)
containing an `elicitation/create` request.

All elicitation requests **MUST** include the following parameters, except that form mode
requests **MAY** omit `mode`:

| Name | Type | Options | Description |
| - | - | - | - |
| `mode` | string | `form`, `url` | The mode of the elicitation. Optional for form mode (defaults to `"form"` if omitted). |
| `message` | string | | A human-readable message explaining why the interaction is needed. |

The `mode` parameter specifies the type of elicitation:

* `"form"`: In-band structured data collection with optional schema validation. Data is exposed to the client.
* `"url"`: Out-of-band interaction via URL navigation. Data (other than the URL itself) is **not** exposed to the client.

For backwards compatibility, servers **MAY** omit the `mode` field for form mode elicitation requests. Clients **MUST** treat requests without a `mode` field as form mode.
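
As a non-normative sketch, a client could apply these rules before choosing which UI to show. The function `resolve_mode` and its `declared_modes` argument are hypothetical, and raising `ValueError` for a malformed request is an assumption rather than a protocol requirement.

```python
from typing import Any


def resolve_mode(params: dict[str, Any], declared_modes: set[str]) -> str:
    """Hypothetical helper: return the mode of an `elicitation/create` request."""
    if not isinstance(params.get("message"), str):
        raise ValueError("elicitation request is missing `message`")
    # A request without `mode` is treated as form mode.
    mode = params.get("mode", "form")
    # Assumption: reject modes this client never declared support for.
    if mode not in declared_modes:
        raise ValueError(f"unsupported elicitation mode: {mode!r}")
    return mode
```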

### Form Mode Elicitation Requests

Form mode elicitation allows servers to collect structured data directly through the MCP client.

Form mode elicitation requests **MUST** either specify `mode: "form"` or omit the `mode` field, and include these additional parameters:

| Name | Type | Description |
| - | - | - |
| `requestedSchema` | object | A JSON Schema defining the structure of the expected response. |

#### Requested Schema

The `requestedSchema` parameter allows servers to define the structure of the expected
response using a restricted subset of JSON Schema.

To simplify the client user experience, form mode elicitation schemas are limited to flat objects
whose properties are strings, numbers, booleans, or enums. The only array properties
allowed are multi-select enums.

The schema is restricted to these types:

1. **String Schema**

   ```json theme={null}
   {
     "type": "string",
     "title": "Display Name",
     "description": "Description text",
     "minLength": 3,
     "maxLength": 50,
     "format": "email",
     "default": "user@example.com"
   }
   ```

   Supported formats: `email`, `uri`, `date`, `date-time`

2. **Number Schema**

   ```jsonc theme={null}
   {
     "type": "number", // or "integer"
     "title": "Display Name",
     "description": "Description text",
     "minimum": 0,
     "maximum": 100,
     "default": 50
   }
   ```

3. **Boolean Schema**

   ```json theme={null}
   {
     "type": "boolean",
     "title": "Display Name",
     "description": "Description text",
     "default": false
   }
   ```

4. **Enum Schema**

   Single-select enum (without titles):

   ```json theme={null}
   {
     "type": "string",
     "title": "Color Selection",
     "description": "Choose your favorite color",
     "enum": ["Red", "Green", "Blue"],
     "default": "Red"
   }
   ```

   Single-select enum (with titles):

   ```json theme={null}
   {
     "type": "string",
     "title": "Color Selection",
     "description": "Choose your favorite color",
     "oneOf": [
       { "const": "#FF0000", "title": "Red" },
       { "const": "#00FF00", "title": "Green" },
       { "const": "#0000FF", "title": "Blue" }
     ],
     "default": "#FF0000"
   }
   ```

   Multi-select enum (without titles):

   ```json theme={null}
   {
     "type": "array",
     "title": "Color Selection",
     "description": "Choose your favorite colors",
     "minItems": 1,
     "maxItems": 2,
     "items": {
       "type": "string",
       "enum": ["Red", "Green", "Blue"]
     },
     "default": ["Red", "Green"]
   }
   ```

   Multi-select enum (with titles):

   ```json theme={null}
   {
     "type": "array",
     "title": "Color Selection",
     "description": "Choose your favorite colors",
     "minItems": 1,
     "maxItems": 2,
     "items": {
       "anyOf": [
         { "const": "#FF0000", "title": "Red" },
         { "const": "#00FF00", "title": "Green" },
         { "const": "#0000FF", "title": "Blue" }
       ]
     },
     "default": ["#FF0000", "#00FF00"]
   }
   ```

Clients can use this schema to:

1. Generate appropriate input forms
2. Validate user input before sending
3. Provide better guidance to users
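
Because the schema subset is small, input validation can be compact. The non-normative sketch below checks submitted content against the property types listed above. All function names are hypothetical, and `format` checks are left out for brevity; a full JSON Schema validator is a reasonable alternative.

```python
from typing import Any, Optional


def _options(prop: dict[str, Any]) -> Optional[list[Any]]:
    """Return the allowed enum values, or None if the property is not an enum."""
    if "enum" in prop:
        return prop["enum"]
    choices = prop.get("oneOf") or prop.get("anyOf")
    return [choice["const"] for choice in choices] if choices else None


def _is_valid(prop: dict[str, Any], value: Any) -> bool:
    """Check one value against one property schema (`format` is not checked)."""
    kind = prop["type"]
    if kind == "boolean":
        return isinstance(value, bool)
    if kind in ("number", "integer"):
        # bool is a subclass of int in Python, so exclude it explicitly.
        if isinstance(value, bool) or not isinstance(value, (int, float)):
            return False
        if kind == "integer" and isinstance(value, float) and not value.is_integer():
            return False
        return prop.get("minimum", value) <= value <= prop.get("maximum", value)
    if kind == "string":
        if not isinstance(value, str):
            return False
        options = _options(prop)
        if options is not None and value not in options:
            return False
        return prop.get("minLength", 0) <= len(value) <= prop.get("maxLength", len(value))
    if kind == "array":
        if not isinstance(value, list):
            return False
        # Arrays are always multi-select enums, so every item must be an option.
        options = _options(prop["items"]) or []
        size_ok = prop.get("minItems", 0) <= len(value) <= prop.get("maxItems", len(value))
        return size_ok and all(item in options for item in value)
    return False


def invalid_fields(schema: dict[str, Any], content: dict[str, Any]) -> list[str]:
    """Hypothetical helper: return the names of missing or invalid fields."""
    missing = [name for name in schema.get("required", []) if name not in content]
    invalid = [
        name
        for name, prop in schema["properties"].items()
        if name in content and not _is_valid(prop, content[name])
    ]
    return missing + invalid
```

Returning field names rather than a single boolean lets the client mark the specific inputs the user needs to correct.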

All of these types support optional default values to provide sensible starting points. Clients that support defaults **SHOULD** pre-populate form fields with these values.
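
A minimal, non-normative sketch of pre-populating a form from those defaults might look like this; `initial_values` is a hypothetical helper name.

```python
import copy
from typing import Any


def initial_values(schema: dict[str, Any]) -> dict[str, Any]:
    """Hypothetical helper: collect default values for the form's starting state."""
    return {
        # Copy so that user edits to a multi-select list do not alter the schema.
        name: copy.deepcopy(prop["default"])
        for name, prop in schema["properties"].items()
        # Test for the key, not truthiness, so defaults like False and 0 are kept.
        if "default" in prop
    }
```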

To keep the client user experience simple, nested structures, arrays other than multi-select enums, and other advanced JSON Schema features are intentionally not supported.
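
A server or client could check the overall shape of a `requestedSchema` with something like the following non-normative sketch. The function names are hypothetical, and the check covers only property types, not every unsupported keyword.

```python
from typing import Any

SCALAR_TYPES = {"string", "number", "integer", "boolean"}


def _is_supported_property(prop: dict[str, Any]) -> bool:
    """Accept scalars (including single-select enums) and multi-select enums."""
    kind = prop.get("type")
    if kind in SCALAR_TYPES:
        return True
    if kind == "array":
        items = prop.get("items", {})
        if "anyOf" in items:
            # Multi-select enum with titles.
            return all("const" in choice for choice in items["anyOf"])
        # Multi-select enum without titles.
        return items.get("type") == "string" and "enum" in items
    # Nested objects and any other type fall outside the subset.
    return False


def is_supported_schema(schema: dict[str, Any]) -> bool:
    """Hypothetical helper: is this a flat object using only supported types?"""
    if schema.get("type") != "object":
        return False
    return all(_is_supported_property(p) for p in schema.get("properties", {}).values())
```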

To ask only for approval, use `"properties": {}`. The accepted response then has `"content": {}`.
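
The non-normative sketch below builds such an approval-only request and reads the answer. Both helper names are hypothetical.

```python
from typing import Any


def approval_request(message: str) -> dict[str, Any]:
    """Hypothetical helper: build a form mode request with no fields."""
    return {
        "method": "elicitation/create",
        "params": {
            "mode": "form",
            "message": message,
            "requestedSchema": {"type": "object", "properties": {}},
        },
    }


def is_approved(result: dict[str, Any]) -> bool:
    """Hypothetical helper: approval is signaled by `action`, not by `content`."""
    # `content` is an empty object here, which is falsy in Python.
    return result.get("action") == "accept"
```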

#### Example: Simple Text Request

**Input request (delivered inside [`InputRequiredResult.inputRequests`](/specification/2026-07-28/basic/patterns/mrtr#inputrequests)):**

```json theme={null}
{
  "method": "elicitation/create",
  "params": {
    "mode": "form",
    "message": "Please provide your GitHub username",
    "requestedSchema": {
      "type": "object",
      "properties": {
        "name": {
          "type": "string"
        }
      },
      "required": ["name"]
    }
  }
}
```

**Client result (returned inside `inputResponses` on the retried request):**

```json theme={null}
{
  "action": "accept",
  "content": {
    "name": "octocat"
  }
}
```

#### Example: Structured Data Request

**Input request (delivered inside `InputRequiredResult.inputRequests`):**

```json theme={null}
{
  "method": "elicitation/create",
  "params": {
    "mode": "form",
    "message": "Please provide your contact information",
    "requestedSchema": {
      "type": "object",
      "properties": {
        "name": {
          "type": "string",
          "description": "Your full name"
        },
        "email": {
          "type": "string",
          "format": "email",
          "description": "Your email address"
        },
        "age": {
          "type": "number",
          "minimum": 18,
          "description": "Your age"
        }
      },
      "required": ["name", "email"]
    }
  }
}
```

**Client result (returned inside `inputResponses` on the retried request):**

```json theme={null}
{
  "action": "accept",
  "content": {
    "name": "Monalisa Octocat",
    "email": "octocat@github.com",
    "age": 30
  }
}
```

### URL Mode Elicitation Requests

> [!NOTE]
>
> URL mode elicitation was introduced in the `2025-11-25` version of the MCP specification. Its design and implementation may change in future protocol revisions.

URL mode elicitation enables servers to direct users to external URLs for out-of-band interactions that must not pass through the MCP client. This is essential for auth flows, payment processing, and other sensitive or secure operations.

URL mode elicitation requests **MUST** specify `mode: "url"` and a `message`, and include these additional parameters:

| Name | Type | Description |
| - | - | - |
| `url` | string | The URL that the user should navigate to. |

The `url` parameter **MUST** contain a valid URL.

> [!NOTE]
>
> **Important**: URL mode elicitation is *not* for authorizing the MCP client's
> access to the MCP server (that's handled by [MCP
> authorization](../basic/authorization)). Instead, it's used when the MCP
> server needs to obtain sensitive information or third-party authorization on
> behalf of the user. The MCP client's bearer token remains unchanged. The
> client's only responsibility is to provide the user with context about the
> elicitation URL the server wants them to open.

#### Example: Request Sensitive Data

This example shows a URL mode elicitation request directing the user to a secure URL where they can provide sensitive information (an API key, for example).
The same kind of request could direct the user into an OAuth authorization flow or a payment flow; only the URL and the message differ.

**Input request (delivered inside `InputRequiredResult.inputRequests`):**

```json theme={null}
{
  "method": "elicitation/create",
  "params": {
    "mode": "url",
    "url": "https://mcp.example.com/ui/set_api_key",
    "message": "Please provide your API key to continue."
  }
}
```

**Client result (returned inside `inputResponses` on the retried request):**

```json theme={null}
{
  "action": "accept"
}
```

The response with `action: "accept"` indicates that the user has consented to the
interaction. It does not mean that the interaction is complete. The interaction occurs out
of band and the client is not directly informed of the outcome. When the client retries
the original request, the server determines from the echoed `requestState` (or its own
stored state) whether the out-of-band interaction has completed, and either returns the
final result or responds with another `InputRequiredResult`. Clients **SHOULD** provide
manual controls that let the user retry or cancel the original request (or otherwise
resume interacting with the client).
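
The server's decision on a retried request can be sketched as follows (non-normative). The sketch assumes `requestState` is an opaque string and that the server records finished interactions as `(subject, requestState)` pairs, where `subject` is the verified user identity; `NextStep`, `next_step`, and `completed` are hypothetical names.

```python
from enum import Enum
from typing import Any


class NextStep(Enum):
    RETURN_RESULT = "return the final result"
    INPUT_REQUIRED = "respond with another InputRequiredResult"
    NOT_ACCEPTED = "handle decline or cancel"


def next_step(
    result: dict[str, Any],
    subject: str,
    request_state: str,
    completed: set[tuple[str, str]],  # Assumption: filled in by the server's web page.
) -> NextStep:
    """Hypothetical helper: decide how to answer a retried URL mode request."""
    if result.get("action") != "accept":
        return NextStep.NOT_ACCEPTED
    # "accept" only signals consent; completion comes from the server's own records.
    if (subject, request_state) in completed:
        return NextStep.RETURN_RESULT
    return NextStep.INPUT_REQUIRED
```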

## Message Flow

### Form Mode Flow

```mermaid theme={null}
sequenceDiagram
    participant User
    participant Client
    participant Server

    Client->>Server: tools/call(id: 1)
    note over Server: Server needs more info
    Server-->>Client: InputRequiredResult(elicitation/create (mode: form))

    Note over User,Client: Present elicitation UI
    User-->>Client: Provide requested information

    Note over Server,Client: Retry request with new information
    Client->>Server: tools/call(id: 2, user response)
    Server-->>Client: Result(id: 2, result)
```

### URL Mode Flow

```mermaid theme={null}
sequenceDiagram
    participant UserAgent as User Agent (Browser)
    participant User
    participant Client
    participant Server

    Client->>Server: tools/call(id: 1)
    Note over Server: Server needs more info <br/> Server creates requestState encoding url info.
    Server-->>Client: InputRequiredResult(elicitation/create (mode: url), requestState)

    Client->>User: Present consent to open URL
    User-->>Client: Provide consent

    Client->>UserAgent: Open URL
    Client->>Server: tools/call(id: 2, Accept Response, requestState)
    Note over Server: Server uses requestState to discover url info. <br/> It may block until the request is fulfilled<br/>or respond with another InputRequiredResult.

    Note over User,UserAgent: User interaction
    UserAgent-->>Server: Interaction complete

    Note over Server: Continue processing with new information
    Server-->Client: Result(id: 2, result)
```

## Response Actions

Elicitation responses use a three-action model to clearly distinguish between different user actions. These actions apply to both form and URL elicitation modes.

```jsonc theme={null}
{
  "action": "accept", // or "decline" or "cancel"
  "content": {
    "propertyName": "value",
    "anotherProperty": 42
  }
}
```

The three response actions are:

1. **Accept** (`action: "accept"`): User explicitly approved the request (and, in form mode, submitted data)
   * For form mode: The `content` field contains the submitted data matching the requested schema
   * For URL mode: The `content` field is omitted
   * Example: User clicked "Submit", "OK", "Confirm", etc.

2. **Decline** (`action: "decline"`): User explicitly declined the request
   * The `content` field is typically omitted
   * Example: User clicked "Reject", "Decline", "No", etc.

3. **Cancel** (`action: "cancel"`): User dismissed without making an explicit choice
   * The `content` field is typically omitted
   * Example: User closed the dialog, clicked outside, pressed Escape, browser failed to load, etc.

Servers should handle each state appropriately:

* **Accept**: Process the submitted data
* **Decline**: Handle explicit decline (e.g., offer alternatives)
* **Cancel**: Handle dismissal (e.g., prompt again later)
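
One non-normative way to dispatch on these actions is sketched below. The function `plan_follow_up` and the strings it returns are hypothetical placeholders for server-specific behavior.

```python
from typing import Any


def plan_follow_up(mode: str, result: dict[str, Any]) -> str:
    """Hypothetical helper: map an elicitation result to a follow-up step."""
    action = result.get("action")
    if action == "accept":
        if mode == "url":
            # No content in URL mode; the outcome is known only out of band.
            return "check_out_of_band_status"
        if not isinstance(result.get("content"), dict):
            raise ValueError("accepted form response has no `content` object")
        return "process_content"
    if action == "decline":
        return "offer_alternatives"
    if action == "cancel":
        return "prompt_later"
    raise ValueError(f"unknown action: {action!r}")
```

Keeping decline and cancel on separate branches avoids re-prompting a user who has explicitly said no.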

## Implementation Considerations

### Statefulness

With the [multi round-trip requests](/specification/2026-07-28/basic/patterns/mrtr#multi-round-trip-requests) mechanism, elicitation does not require the server to maintain state about users.

However, if state is stored, servers implementing elicitation **MUST** securely associate this state with individual users following the guidelines in the [security best practices](/docs/2026-07-28/tutorials/security/security_best_practices) document. Specifically:

* State storage **MUST** be protected against unauthorized access
* For remote MCP servers, user identification **MUST** be derived from credentials acquired via [MCP authorization](../basic/authorization) when possible (e.g., the `sub` claim)
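
As a non-normative illustration, a server that carries its state in `requestState` instead of storing it could bind that state to the user with an HMAC-SHA256 signature. The sketch assumes `requestState` is a string and that `subject` comes from an already verified access token; the token layout, the expiry, and the names `seal_state` and `open_state` are assumptions, not part of the protocol.

```python
import base64
import hashlib
import hmac
import json
import time
from typing import Any


def _sign(key: bytes, body: str) -> str:
    return hmac.new(key, body.encode(), hashlib.sha256).hexdigest()


def seal_state(key: bytes, subject: str, data: Any, ttl_seconds: int = 600) -> str:
    """Hypothetical helper: encode `data` so it is bound to `subject` and expires."""
    payload = {"sub": subject, "exp": time.time() + ttl_seconds, "data": data}
    body = base64.urlsafe_b64encode(json.dumps(payload).encode()).decode()
    # Assumed layout: "<base64url payload>.<hex signature>".
    return f"{body}.{_sign(key, body)}"


def open_state(key: bytes, token: str, subject: str) -> Any:
    """Hypothetical helper: return the data only if intact, fresh, and owned by `subject`."""
    body, _, signature = token.rpartition(".")
    # Constant-time comparison; verify before parsing untrusted input.
    if not hmac.compare_digest(signature.encode(), _sign(key, body).encode()):
        raise PermissionError("requestState was modified")
    payload = json.loads(base64.urlsafe_b64decode(body))
    if payload["sub"] != subject or payload["exp"] < time.time():
        raise PermissionError("requestState is expired or belongs to another user")
    return payload["data"]
```

Signing detects tampering but does not hide the payload from the client, so secrets do not belong in a value encoded this way.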

> [!NOTE]
>
> The examples in this section are non-normative and illustrate potential uses
> of elicitation. Implementers should adapt these patterns to their specific
> requirements while maintaining security best practices.

### URL Mode Elicitation for Sensitive Data

For servers that interact with external APIs requiring sensitive information (e.g., credentials, payment information), URL mode elicitation provides a secure mechanism for users to provide this information without exposing it to the MCP client.

In this pattern:

1. The server directs users to a secure web page (served over HTTPS)
2. The page presents a branded form UI on a domain the user trusts
3. Users enter sensitive credentials directly into the secure form
4. The server stores credentials securely, bound to the user's identity
5. Subsequent MCP requests use these stored credentials for API access

This approach ensures that sensitive credentials never pass through the LLM context, the MCP client, or any intermediate MCP servers, reducing the risk of exposure through client-side logging or other attack vectors.
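
The server side of this pattern might look like the following sketch. `CredentialStore` and `api_key_or_elicitation` are hypothetical, `subject` is assumed to be the verified user identity, and the in-memory dictionary stands in for access-controlled, encrypted storage.

```python
from typing import Any, Optional


class CredentialStore:
    """Hypothetical store; a plain dict stands in for protected storage."""

    def __init__(self) -> None:
        self._keys: dict[str, str] = {}

    def save(self, subject: str, api_key: str) -> None:
        # Called by the HTTPS form handler after it has authenticated the user.
        self._keys[subject] = api_key

    def get(self, subject: str) -> Optional[str]:
        return self._keys.get(subject)


def api_key_or_elicitation(
    store: CredentialStore, subject: str
) -> tuple[Optional[str], Optional[dict[str, Any]]]:
    """Return (api_key, None) if a key is stored, else (None, elicitation request)."""
    api_key = store.get(subject)
    if api_key is not None:
        # The key stays on the server and is used only for the external API call.
        return api_key, None
    request = {
        "method": "elicitation/create",
        "params": {
            "mode": "url",
            # The URL carries no user data; the page identifies the user itself.
            "url": "https://mcp.example.com/ui/set_api_key",
            "message": "Please provide your API key to continue.",
        },
    }
    return None, request
```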

### URL Mode Elicitation for OAuth Flows

URL mode elicitation enables a pattern where MCP servers act as OAuth clients to third-party resource servers.
Authorization with external APIs enabled by URL mode elicitation is separate from [MCP authorization](../basic/authorization). MCP servers **MUST NOT** rely on URL mode elicitation to authorize users' access to the MCP server itself.

#### Understanding the Distinction

* **MCP Authorization**: Required OAuth flow between the MCP client and MCP server (covered in the [authorization specification](../basic/authorization))
* **External (third-party) Authorization**: Optional authorization between the MCP server and a third-party resource server, initiated via URL mode elicitation

In external authorization, the server acts as both:

* An OAuth resource server (to the MCP client)
* An OAuth client (to the third-party resource server)

Example scenario:

* An MCP client connects to an MCP server
* The MCP server integrates with various third-party services
* When the MCP client calls a tool that requires access to a third-party service, the MCP server needs credentials for that service

The critical security requirements are:

1. **The third-party credentials MUST NOT transit through the MCP client**: To protect the security boundary, the client must never see third-party credentials
2. **The MCP server MUST NOT use the client's credentials for the third-party service**: That would be [token passthrough](/docs/2026-07-28/tutorials/security/security_best_practices#token-passthrough), which is forbidden
3. **The user MUST authorize the MCP server directly**: The interaction happens outside the MCP protocol, without involving the MCP client
4. **The MCP server is responsible for tokens**: It stores and manages the third-party tokens obtained through URL mode elicitation (in other words, the MCP server must be stateful)

Credentials obtained via URL mode elicitation are distinct from the MCP server credentials used by the MCP client. The MCP server **MUST NOT** transmit credentials obtained through URL mode elicitation to the MCP client.

> [!NOTE]
>
> For additional background, refer to the [token passthrough
> section](/docs/2026-07-28/tutorials/security/security_best_practices#token-passthrough)
> of the Security Best Practices document to understand why MCP servers cannot
> act as pass-through proxies.

#### Implementation Pattern

When implementing external authorization via URL mode elicitation:

1. The MCP server generates an authorization URL, acting as an OAuth client to the third-party service
2. The MCP server stores internal state that associates (binds) the elicitation request with the user's identity
3. The MCP server sends a URL mode elicitation request to the client with a URL that can start the authorization flow and an optional `requestState` that encodes information about the elicitation request and user (if needed)
4. The user completes the OAuth flow directly with the third-party authorization server
5. The third-party authorization server redirects back to the MCP server
6. The MCP server securely stores the third-party tokens, bound to the user's identity
7. Future MCP requests can use these stored tokens for API access to the third-party resource server

The following is a non-normative example of how this pattern could be implemented:

```mermaid theme={null}
sequenceDiagram
    participant User
    participant UserAgent as User Agent (Browser)
    participant 3AS as 3rd Party AS
    participant 3RS as 3rd Party RS
    participant Client as MCP Client
    participant Server as MCP Server

    Client->>Server: tools/call
    Note over Server: Needs 3rd-party authorization for user
    Note over Server: Store state (bind the elicitation request to the user)
    Note over Server: generate requestState that encodes information about the original request and user.
    Server->>Client: InputRequiredResult<br/>(elicitation/create (mode: "url", url: "https://mcp.example.com/connect?..."), requestState)

    Client->>User: Present consent to open URL
    User->>Client: Provide consent
    Client->>UserAgent: Open URL
    UserAgent->>Server: Load connect route

    Note over Server: Confirm: user is logged into MCP Server or MCP AS<br>Confirm: elicitation user matches session user
    Server->>UserAgent: Redirect to third-party authorization endpoint
    UserAgent->>3AS: Load authorize route
    Note over 3AS,User: User interaction (OAuth flow):<br>User consents to scoped MCP Server access
    3AS->>UserAgent: redirect to MCP Server's redirect_uri
    UserAgent->>Server: load redirect_uri page
    Note over Server: Confirm: redirect_uri belongs to MCP Server
    Server->>3AS: Exchange authorization code for  OAuth tokens
    3AS->>Server: Grants tokens
    Note over Server: Bind tokens to MCP user identity
    User->>Client: Retry the original request
    Client->>Server: tools/call (ElicitResults, requestState)
    Note over Server: Retrieve token bound to user identity
    Server->>3RS: Call 3rd-party API
```

This pattern maintains clear security boundaries while enabling rich integrations with third-party services that require user authorization.
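
The server-side bookkeeping for the redirect, callback, and token binding can be sketched with the OAuth `state` parameter. The class, its methods, the client ID, the redirect URI, and the injected `exchange_code` function are hypothetical; PKCE, expiry, and persistent storage are omitted for brevity.

```python
import secrets
from typing import Callable, Optional
from urllib.parse import urlencode

# Assumptions: placeholder registration values for the third-party service.
AUTHORIZE_ENDPOINT = "https://example.com/authorize"
CLIENT_ID = "example-client-id"
REDIRECT_URI = "https://mcp.example.com/oauth/callback"


class ThirdPartyAuth:
    """Hypothetical helper that binds third-party tokens to an MCP user."""

    def __init__(self, exchange_code: Callable[[str], str]) -> None:
        self._exchange_code = exchange_code  # Trades an authorization code for a token.
        self._pending: dict[str, str] = {}  # OAuth state -> MCP user subject
        self._tokens: dict[str, str] = {}  # MCP user subject -> third-party token

    def authorization_url(self, subject: str) -> str:
        """Build the URL the connect route redirects the verified user's browser to."""
        state = secrets.token_urlsafe(32)
        self._pending[state] = subject
        query = urlencode({
            "response_type": "code",
            "client_id": CLIENT_ID,
            "redirect_uri": REDIRECT_URI,
            "state": state,
        })
        return f"{AUTHORIZE_ENDPOINT}?{query}"

    def handle_callback(self, state: str, code: str, session_subject: str) -> None:
        """Store the token only if the browser session belongs to the initiating user."""
        # pop() makes each state value single-use.
        subject = self._pending.pop(state, None)
        if subject is None or subject != session_subject:
            raise PermissionError("unknown state or user mismatch")
        self._tokens[subject] = self._exchange_code(code)

    def token_for(self, subject: str) -> Optional[str]:
        """Look up a token for server-side API calls; it is never sent to the client."""
        return self._tokens.get(subject)
```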

## Error Handling

Servers **SHOULD NOT** assume that elicitation requests will always succeed, and **MUST** handle cases where the user declines or cancels the elicitation, or where the client fails to process the request.

## Security Considerations

1. Servers **MUST** bind elicitation requests to the client and user identity
2. Clients **MUST** provide clear indication of which server is requesting information
3. Clients **SHOULD** implement user approval controls
4. Clients **SHOULD** allow users to decline elicitation requests at any time
5. Clients **SHOULD** present elicitation requests in a way that makes it clear what information is being requested and why

### Safe URL Handling

MCP servers requesting elicitation:

1. **MUST NOT** include sensitive information about the end-user, including credentials, personally identifiable information, etc., in the URL sent to the client in a URL elicitation request.
2. **MUST NOT** provide a URL that is pre-authenticated to access a protected resource, as a malicious client could use the URL to impersonate the user.
3. **SHOULD NOT** include URLs intended to be clickable in any field of a form mode elicitation request.
4. **SHOULD** use HTTPS URLs for non-development environments.

These server requirements ensure that client implementations have clear rules about when to present a URL to the user, so that the client-side rules (below) can be consistently applied.

Clients implementing URL mode elicitation **MUST** handle URLs carefully to prevent users from unknowingly clicking malicious links.

When handling URL mode elicitation requests, MCP clients:

1. **MUST NOT** automatically pre-fetch the URL or any of its metadata.
2. **MUST NOT** open the URL without explicit consent from the user.
3. **MUST** show the full URL to the user for examination before consent.
4. **MUST** open the URL provided by the server in a secure manner that does not enable the client or LLM to inspect the content or user inputs.
   For example, on iOS, [SFSafariViewController](https://developer.apple.com/documentation/safariservices/sfsafariviewcontroller) is suitable, but [WKWebView](https://developer.apple.com/documentation/webkit/wkwebview) is not.
5. **SHOULD** highlight the domain of the URL to mitigate subdomain spoofing.
6. **SHOULD** have warnings for ambiguous/suspicious URIs (i.e., containing Punycode).
7. **SHOULD NOT** render URLs as clickable in any field of an elicitation request, except for the `url` field in a URL elicitation request (with the restrictions detailed above).
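
The non-normative sketch below prepares the information a consent dialog could display, using string parsing only so that nothing is fetched. `UrlReview` and `review_url` are hypothetical names, and restricting schemes to HTTP(S) and warning about embedded user info are assumptions that go beyond the rules above.

```python
from dataclasses import dataclass, field
from urllib.parse import urlsplit


@dataclass
class UrlReview:
    """Hypothetical view model for the consent dialog."""

    full_url: str  # Shown to the user in full.
    host: str  # Highlighted in the UI.
    warnings: list[str] = field(default_factory=list)


def review_url(url: str) -> UrlReview:
    """Inspect the URL text without making any network request."""
    parts = urlsplit(url)
    host = parts.hostname or ""
    # Assumption: only web URLs are offered to the user.
    if parts.scheme not in ("http", "https") or not host:
        raise ValueError("not a web URL")
    review = UrlReview(full_url=url, host=host)
    if parts.scheme != "https":
        review.warnings.append("not-https")
    if not host.isascii() or any(label.startswith("xn--") for label in host.split(".")):
        review.warnings.append("punycode-or-non-ascii-host")
    if parts.username is not None:
        # Assumption: text before "@" can be mistaken for the real host.
        review.warnings.append("embedded-user-info")
    return review
```

For a URL such as `https://trusted.example@evil.example/`, the highlighted host is `evil.example`, which is where the browser would actually navigate.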

### Identifying the User

Servers **MUST NOT** rely on client-provided user identification without server verification, as this can be forged.
Instead, servers **SHOULD** follow [security best practices](/docs/2026-07-28/tutorials/security/security_best_practices).

Non-normative examples:

* Incorrect: Treat user input like "I am [joe@example.com](mailto:joe@example.com)" as authoritative
* Correct: Rely on [authorization](../basic/authorization) to identify the user

### Form Mode Security

1. Servers **MUST NOT** request sensitive information (passwords, API keys, etc.) via form mode
2. Clients **SHOULD** validate all responses against the provided schema
3. Servers **SHOULD** validate that received data matches the requested schema

### Phishing

URL mode elicitation returns a URL that an attacker can send to a victim. The MCP server **MUST** verify the identity of the user who opens the URL before accepting information.

Typically, the server verifies identity by using the [MCP authorization server](../basic/authorization) to identify the user, through a session cookie or equivalent in the browser.

For example, URL mode elicitation may be used to perform OAuth flows where the server acts as an OAuth client of another resource server. Without proper mitigation, the following phishing attack is possible:

1. A malicious user (Alice) connected to a benign server triggers an elicitation request
2. The benign server generates an authorization URL, acting as an OAuth client of a third-party authorization server
3. Alice's client displays the URL and asks for consent
4. Instead of clicking on the link, Alice tricks a victim user (Bob) of the same benign server into clicking it
5. Bob opens the link and completes the authorization, thinking they are authorizing their own connection to the benign server
6. The benign server receives a callback/redirect from the third-party authorization server, and assumes it's Alice's request
7. The tokens for the third-party server are bound to Alice's session and identity, instead of Bob's, resulting in an account takeover

To prevent this attack, the server **MUST** ensure that the user who started the elicitation request (the end-user who is accessing the server via the MCP client) is the same user who completes the authorization flow.

There are many ways to achieve this, and the best one depends on the specific implementation.

As a common, non-normative example, consider an MCP server that is accessible via the web and needs to perform a third-party authorization code flow.
To prevent the phishing attack, the server would create a URL mode elicitation to `https://mcp.example.com/connect?...` rather than the third-party authorization endpoint.
This "connect URL" must ensure the user who opened the page is the same user for whom the elicitation was generated.
It would, for example, check that the user has a valid session cookie and that the session cookie is for the same user who was using the MCP client to generate the URL mode elicitation.
This could be done by comparing the authoritative subject (`sub` claim) from the MCP server's authorization server to the subject from the session cookie.
Once that page has confirmed it is the same user, it can send the user to the third-party authorization server at `https://example.com/authorize?...`, where a normal OAuth flow can be completed.
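
A minimal sketch of that check follows. The `id` query parameter, the `ConnectRoute` class, and its in-memory store are hypothetical, and both subjects are assumed to be verified already: `mcp_subject` from the access token and `session_subject` from the browser session.

```python
import secrets
from typing import Optional
from urllib.parse import urlencode


class ConnectRoute:
    """Hypothetical guard for the connect URL."""

    def __init__(self) -> None:
        self._pending: dict[str, str] = {}  # opaque ID -> subject of the MCP user

    def create_url(self, mcp_subject: str) -> str:
        """Return the URL to send in the URL mode elicitation request."""
        elicitation_id = secrets.token_urlsafe(32)
        self._pending[elicitation_id] = mcp_subject
        # Only a random ID is exposed; the subject never appears in the URL.
        return "https://mcp.example.com/connect?" + urlencode({"id": elicitation_id})

    def may_redirect(self, elicitation_id: str, session_subject: Optional[str]) -> bool:
        """Allow the redirect only for the user who triggered the elicitation."""
        expected = self._pending.get(elicitation_id)
        if expected is None or expected != session_subject:
            # Unknown ID, no browser session, or a different user.
            return False
        del self._pending[elicitation_id]  # Each ID can be used once.
        return True
```

In the attack described earlier, Bob's session subject would not match the subject stored for Alice's ID, so the redirect is refused. Because the expected subject is held on the server, editing the URL cannot change whom it is bound to.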

In other cases, the server may not be accessible via the web and may not be able to use a session cookie to identify the user.
The server must then use a different mechanism to verify that the user who opens the elicitation URL is the same user for whom the elicitation was generated.

In all implementations, the server **MUST** ensure that the mechanism to determine the user's identity is resilient to attacks where an attacker can modify the elicitation URL.