# Roots
Source: https://modelcontextprotocol.io/specification/2026-07-28/client/roots

> [!WARNING]
>
> **Deprecated**: The Roots feature is deprecated as of protocol version
> `2026-07-28`
> ([SEP-2577](https://github.com/modelcontextprotocol/modelcontextprotocol/pull/2577)).
> Under the [feature lifecycle policy](/community/feature-lifecycle), it remains
> in the specification for at least twelve months after this revision's release
> before it becomes eligible for removal. New implementations **SHOULD NOT**
> adopt it; existing implementations **SHOULD** migrate to passing directories
> or files via tool parameters, resource URIs, or server configuration. See the
> [deprecated features registry](/specification/2026-07-28/deprecated).

The Model Context Protocol (MCP) provides a standardized way for clients to expose
filesystem "roots" to servers. Roots inform servers about the directories and files the
client considers relevant, so that servers can focus their operations accordingly. They
are informational guidance rather than an access-control mechanism. The protocol does
not enforce that servers stay within roots. Servers can request the list of roots from
supporting clients.

## User Interaction Model

Roots in MCP are typically exposed through workspace or project configuration interfaces.

For example, an implementation could offer a workspace or project picker that lets users
select the directories and files the server should work with. The picker can be combined
with automatic workspace detection based on version control metadata or project files.

However, implementations are free to expose roots through any interface pattern that
suits their needs; the protocol itself does not mandate a specific user interaction
model.
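
As one illustration of automatic workspace detection, the minimal sketch below walks up
from a starting directory until it finds a marker entry. The function name
`detect_workspace` and the choice of `.git` as the default marker are assumptions made
for this example; the protocol does not prescribe either.

```python
from pathlib import Path
from typing import Optional, Sequence


def detect_workspace(start: str, markers: Sequence[str] = (".git",)) -> Optional[Path]:
    """Hypothetical helper: return the nearest ancestor holding a marker entry."""
    current = Path(start).resolve()
    # Check the starting directory first, then each parent up to the filesystem root.
    for directory in (current, *current.parents):
        # Assumption: the presence of a marker such as ".git" identifies a workspace.
        if any((directory / marker).exists() for marker in markers):
            return directory
    return None  # No workspace found; a client could fall back to asking the user.
```

A client might use the result only to preselect an entry in its picker, leaving the final
choice to the user.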

## Capabilities

Clients that support roots **MUST** declare the `roots` capability on each request, under
the `io.modelcontextprotocol/clientCapabilities` key of `_meta`:

```json
{
  "_meta": {
    "io.modelcontextprotocol/clientCapabilities": {
      "roots": {}
    }
  }
}
```
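
Because the capability travels with each request, a server can check it per request. The
following is a minimal sketch, assuming the object that carries `_meta` has already been
parsed into a dictionary; the helper name `client_supports_roots` is hypothetical.

```python
CAPABILITIES_KEY = "io.modelcontextprotocol/clientCapabilities"


def client_supports_roots(params: dict) -> bool:
    """Hypothetical helper: report whether this request declares `roots`."""
    # Assumption: `params` is the parsed object that contains `_meta`.
    meta = params.get("_meta") or {}
    capabilities = meta.get(CAPABILITIES_KEY) or {}
    # Test for the key, not its value: the declared value is an empty object.
    return "roots" in capabilities
```

The check uses key presence because an empty dictionary is falsy in Python, so testing
the value of `roots` would misreport a supporting client as unsupported.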

## Protocol Messages

### Listing Roots

To retrieve roots while processing a client request, a server responds with an
`InputRequiredResult` containing a `roots/list` request:

**Input request (delivered inside [`InputRequiredResult.inputRequests`](/specification/2026-07-28/basic/patterns/mrtr#inputrequests)):**

```json
{
  "method": "roots/list"
}
```

**Client result (returned inside `inputResponses` on the retried request):**

```json
{
  "roots": [
    {
      "uri": "file:///home/user/projects/myproject",
      "name": "My Project"
    }
  ]
}
```
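
The server side of this exchange can be sketched as a handler with two branches: ask for
roots when they are missing, and proceed when they arrive. In this sketch,
`inputRequests` and `inputResponses` are maps sharing a server-chosen key, and
`inputResponses` arrives in the request parameters. The names `handle_tool_call` and
`ROOTS_KEY` and the `requestState` value are hypothetical.

```python
ROOTS_KEY = "workspace_roots"  # Hypothetical key linking the request to its response.


def handle_tool_call(params: dict) -> dict:
    """Hypothetical handler: request roots first, then use them on the retry."""
    # inputResponses is a map found in the request parameters.
    responses = params.get("inputResponses") or {}
    if ROOTS_KEY not in responses:
        # First pass: return an InputRequiredResult asking for roots.
        return {
            "resultType": "input_required",
            "inputRequests": {ROOTS_KEY: {"method": "roots/list"}},
            "requestState": "awaiting-roots",  # Placeholder value.
        }
    # Retried request: the client result holds the `roots` array.
    roots = responses[ROOTS_KEY]["roots"]
    # Placeholder for real tool work: report the URIs that were received.
    uris = "\n".join(root["uri"] for root in roots)
    return {"resultType": "complete", "content": [{"type": "text", "text": uris}]}
```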

## Message Flow

```mermaid
sequenceDiagram
    participant Server
    participant Client

    Note over Server,Client: Initial Request
    Client->>Server: tools/call(id: 1)
    Server-->>Client: InputRequiredResult(roots/list)
    Client->>Server: tools/call(id: 2, inputResponses{key: roots} + requestState)
```
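
From the client's side, the flow in the diagram can be sketched as a retry loop. This is a
minimal sketch: `send` is a hypothetical transport function that
returns the parsed result, a `resultType` of `"input_required"` marks a result as requiring input,
`inputResponses` and `requestState` are placed in `params`, and the `max_rounds` limit is
an illustrative safeguard rather than a protocol rule.

```python
import itertools
from typing import Callable

_ids = itertools.count(1)  # Each attempt uses a new JSON-RPC id.


def call_tool(send: Callable[[dict], dict], params: dict, roots: list,
              max_rounds: int = 5) -> dict:
    """Hypothetical client loop that answers roots/list and retries the call."""
    current = dict(params)
    for _ in range(max_rounds):  # Illustrative safeguard: bound the number of attempts.
        result = send({"jsonrpc": "2.0", "id": next(_ids),
                       "method": "tools/call", "params": current})
        # Only a resultType of "input_required" asks for a retry.
        if result.get("resultType") != "input_required":
            return result
        responses = {}
        # inputRequests is optional in an InputRequiredResult.
        for key, request in result.get("inputRequests", {}).items():
            if request["method"] != "roots/list":
                raise NotImplementedError(request["method"])
            responses[key] = {"roots": roots}  # Answer under the same key.
        # Rebuild the retry from the original params plus any answers.
        current = dict(params)
        if responses:
            current["inputResponses"] = responses
        if "requestState" in result:
            current["requestState"] = result["requestState"]  # Echoed unchanged.
    raise RuntimeError("server kept requesting input")
```

As in the diagram, the retry is a new request with a different `id`, not a reply to the
server's message.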

## Data Types

### Root

A root definition includes:

* `uri`: Unique identifier for the root. This **MUST** be a `file://` URI in the current
  specification.
* `name`: Optional human-readable name for display purposes.
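
These two fields can be built and checked with a few lines of code. The sketch below is
illustrative only; `make_root` and `is_valid_root` are hypothetical helpers, and the
check covers just the two rules listed above.

```python
from pathlib import Path
from typing import Optional


def make_root(path: str, name: Optional[str] = None) -> dict:
    """Hypothetical helper: build a root from a local path."""
    # resolve() makes the path absolute; as_uri() percent-encodes it as file://.
    root = {"uri": Path(path).resolve().as_uri()}
    if name is not None:
        root["name"] = name  # Omit the optional field when no name is given.
    return root


def is_valid_root(root: dict) -> bool:
    """Hypothetical helper: require a file:// uri and a string name if present."""
    uri = root.get("uri")
    if not isinstance(uri, str) or not uri.startswith("file://"):
        return False
    return isinstance(root.get("name", ""), str)
```

Using `as_uri()` instead of concatenating `file://` with the path keeps characters such as
spaces correctly encoded.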

Example roots for different use cases:

#### Project Directory

```json
{
  "uri": "file:///home/user/projects/myproject",
  "name": "My Project"
}
```

#### Multiple Repositories

```json
[
  {
    "uri": "file:///home/user/repos/frontend",
    "name": "Frontend Repository"
  },
  {
    "uri": "file:///home/user/repos/backend",
    "name": "Backend Repository"
  }
]
```

## Error Handling

If an error occurs while the client is handling the `roots/list` request, the client does
not need to retry the initial call to report it. In the `InputRequiredResult` pattern, the
server is not waiting for a response.
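
In practice, a client could handle the failure locally and skip the retry. This minimal
sketch assumes a hypothetical `list_roots` callback that raises `OSError` on failure and
treats `inputRequests` as a map containing only `roots/list` requests; the helper name
`build_retry_params` is also hypothetical.

```python
import logging
from typing import Callable, Optional

logger = logging.getLogger(__name__)


def build_retry_params(params: dict, input_required: dict,
                       list_roots: Callable[[], list]) -> Optional[dict]:
    """Hypothetical helper: return retry params, or None to abandon the call."""
    try:
        roots = list_roots()  # Assumption: raises OSError when roots are unavailable.
    except OSError as exc:
        # Record the failure locally; nothing is sent back to the server.
        logger.warning("could not list roots: %s", exc)
        return None
    # Assumption: every entry in inputRequests is a roots/list request.
    responses = {key: {"roots": roots} for key in input_required["inputRequests"]}
    retry = {**params, "inputResponses": responses}
    if "requestState" in input_required:
        retry["requestState"] = input_required["requestState"]
    return retry
```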

## Security Considerations

1. Clients **MUST**:
   * Only expose roots with appropriate permissions
   * Validate all root URIs to prevent path traversal
   * Implement proper access controls
   * Monitor root accessibility

2. Servers **SHOULD**:
   * Handle cases where roots become unavailable
   * Respect root boundaries during operations
   * Validate all paths against provided roots
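
One way a server might validate a path against the provided roots is to canonicalize both
sides and then test containment. The sketch below assumes local `file://` URIs, a
filesystem shared with the client, and Python 3.9 or later; `root_to_path` and
`is_within_roots` are hypothetical names.

```python
from pathlib import Path
from urllib.parse import urlparse
from urllib.request import url2pathname


def root_to_path(uri: str) -> Path:
    """Hypothetical helper: convert a local file:// URI to a canonical path."""
    parsed = urlparse(uri)
    # Assumption: only URIs naming the local host are accepted.
    if parsed.scheme != "file" or parsed.netloc not in ("", "localhost"):
        raise ValueError(f"unsupported root URI: {uri}")
    # url2pathname decodes percent escapes; resolve() removes ".." and symlinks.
    return Path(url2pathname(parsed.path)).resolve()


def is_within_roots(candidate: str, roots: list) -> bool:
    """Hypothetical helper: True if the path is a root or lies beneath one."""
    resolved = Path(candidate).resolve()
    for root in roots:
        base = root_to_path(root["uri"])
        # Skip roots that no longer exist, then compare whole path components.
        if base.exists() and resolved.is_relative_to(base):
            return True
    return False
```

Comparing path components rather than string prefixes prevents `/repos/app-secrets` from
matching a root at `/repos/app`. A check like this is still subject to races if the
filesystem changes afterward, so it does not replace operating system access controls.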

## Implementation Guidelines

1. Clients **SHOULD**:
   * Prompt users for consent before exposing roots to servers
   * Provide clear user interfaces for root management
   * Validate that roots are accessible before exposing them
   * Monitor for root changes

2. Servers **SHOULD**:
   * Check for the `roots` capability before requesting roots
   * Respect root boundaries during operations
   * Cache root information appropriately
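
The client guidelines on consent and accessibility can be sketched as a filter that runs
whenever roots are requested. This is a minimal sketch: `roots_to_expose` is a
hypothetical name, `ask_consent` stands in for the client's user interface, and treating
read permission as "accessible" is an assumption.

```python
import os
from pathlib import Path
from typing import Callable, Iterable


def roots_to_expose(candidates: Iterable[str],
                    ask_consent: Callable[[Path], bool]) -> list:
    """Hypothetical helper: keep readable paths that the user approves."""
    roots = []
    for candidate in candidates:
        path = Path(candidate).resolve()
        # Assumption: accessible means readable; missing paths also fail this test.
        if not os.access(path, os.R_OK):
            continue
        # Prompt only for paths that passed the accessibility check.
        if ask_consent(path):
            roots.append({"uri": path.as_uri(), "name": path.name})
    return roots
```

Rebuilding the list for each `roots/list` request picks up paths that were removed since
the last call. An `ask_consent` implementation could remember earlier decisions to avoid
prompting the user repeatedly.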