# Sampling
Source: https://modelcontextprotocol.io/specification/2026-07-28/client/sampling

> [!WARNING]
>
> **Deprecated**: The Sampling feature is deprecated as of protocol version
> `2026-07-28`
> ([SEP-2577](https://github.com/modelcontextprotocol/modelcontextprotocol/pull/2577)).
> Under the [feature lifecycle policy](/community/feature-lifecycle), it remains
> in the specification for at least twelve months after this revision's release
> before it becomes eligible for removal. New implementations **SHOULD NOT**
> adopt it; existing implementations **SHOULD** migrate to integrating directly
> with LLM provider APIs. See the [deprecated features
> registry](/specification/2026-07-28/deprecated).

The Model Context Protocol (MCP) provides a standardized way for servers to request LLM
sampling ("completions" or "generations") from language models via clients. This flow
lets clients keep control over model access, selection, and permissions while giving
servers access to AI capabilities without needing API keys of their own.
Servers can request text-, audio-, or image-based interactions and optionally include
context from MCP servers in their prompts.

## User Interaction Model

Sampling in MCP allows servers to implement agentic behaviors by enabling LLM calls to
occur *nested* inside other MCP server features.

Implementations are free to expose sampling through any interface pattern that suits
their needs; the protocol itself does not mandate any specific user interaction
model.

> [!WARNING]
>
> For trust & safety and security, there **SHOULD** always
> be a human in the loop with the ability to deny sampling requests.
>
> Applications **SHOULD**:
>
> * Provide UI that makes it easy and intuitive to review sampling requests
> * Allow users to view and edit prompts before sending
> * Present generated responses for review before delivery

## Tools in Sampling

Servers can request that the client's LLM use tools during sampling by providing a `tools` array and an optional `toolChoice` configuration in their sampling requests. The tool definitions in the `tools` array are scoped to the sampling request and do not need to correspond to registered tools. This enables servers to implement agentic behaviors in which the LLM calls specially designated tools, receives the results, and continues the conversation, all within a single sampling request flow.

Clients **MUST** declare support for tool use via the `sampling.tools` capability to receive tool-enabled sampling requests. Servers **MUST NOT** send tool-enabled sampling requests to clients that have not declared this capability.
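
A minimal sketch of this server-side check, assuming the client's declared capabilities have already been parsed into a dictionary. The function `build_sampling_params` and the choice to raise `ValueError` are hypothetical and not part of the specification or any SDK.

```python
from typing import Any, Optional


# Hypothetical helper, not an SDK function.
def build_sampling_params(
    client_capabilities: dict[str, Any],
    messages: list[dict[str, Any]],
    max_tokens: int,
    tools: Optional[list[dict[str, Any]]] = None,
    tool_choice: Optional[dict[str, str]] = None,
) -> dict[str, Any]:
    """Build sampling/createMessage params, refusing undeclared features."""
    sampling = client_capabilities.get("sampling")
    if sampling is None:
        raise ValueError("client did not declare the sampling capability")

    params: dict[str, Any] = {"messages": messages, "maxTokens": max_tokens}
    if tools or tool_choice:
        # Test for key presence: the declared value is {}, which is falsy.
        if "tools" not in sampling:
            raise ValueError("client did not declare sampling.tools")
        if tools:
            params["tools"] = tools
        if tool_choice:
            params["toolChoice"] = tool_choice
    return params
```

Because capabilities are declared as empty objects, the check looks for the presence of the key rather than the truthiness of its value.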

## Capabilities

Clients that support sampling **MUST** declare the `sampling` capability under the
`io.modelcontextprotocol/clientCapabilities` key of `_meta` on each request:

**Basic sampling:**

```json
{
  "_meta": {
    "io.modelcontextprotocol/clientCapabilities": {
      "sampling": {}
    }
  }
}
```

**With tool use support:**

```json
{
  "_meta": {
    "io.modelcontextprotocol/clientCapabilities": {
      "sampling": {
        "tools": {}
      }
    }
  }
}
```

**With context inclusion support (deprecated):**

```json
{
  "_meta": {
    "io.modelcontextprotocol/clientCapabilities": {
      "sampling": {
        "context": {}
      }
    }
  }
}
```

> [!NOTE]
>
> The `includeContext` parameter values `"thisServer"` and `"allServers"` are
> deprecated under the [feature lifecycle
> policy](/community/feature-lifecycle#deprecating-a-feature)
> ([SEP-2596](https://github.com/modelcontextprotocol/modelcontextprotocol/pull/2596));
> they will be removed no later than the Sampling feature itself. Servers
> **SHOULD** avoid using these values (for example, by omitting `includeContext`,
> which defaults to `"none"`), and **SHOULD NOT** use them unless the client
> declares the `sampling.context` capability. See the [deprecated features
> registry](/specification/2026-07-28/deprecated).
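
One way a server might read the declaration from a request's `_meta` object and decide whether to send `includeContext` at all. The function names are hypothetical, and silently omitting the field when the capability is missing is an assumed policy rather than a requirement.

```python
from typing import Any, Optional

# The whole string is a single key; the dots do not denote nesting.
CAPABILITIES_KEY = "io.modelcontextprotocol/clientCapabilities"


# Hypothetical helper.
def sampling_capability(meta: dict[str, Any]) -> Optional[dict[str, Any]]:
    """Return the declared sampling capability, or None if it is absent."""
    return meta.get(CAPABILITIES_KEY, {}).get("sampling")


# Hypothetical helper.
def include_context_params(
    meta: dict[str, Any], wanted: str = "none"
) -> dict[str, str]:
    """Return the includeContext entry to merge into the request params."""
    sampling = sampling_capability(meta) or {}
    # Assumed policy: omit the field (equivalent to "none") unless the client
    # declared sampling.context.
    if wanted == "none" or "context" not in sampling:
        return {}
    return {"includeContext": wanted}
```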

## Protocol Messages

### Creating Messages

To request a language model generation while processing a client request, servers send an `InputRequiredResult` containing a `sampling/createMessage` request:

**Input request (delivered inside [`InputRequiredResult.inputRequests`](/specification/2026-07-28/basic/patterns/mrtr#inputrequests)):**

```json
{
  "method": "sampling/createMessage",
  "params": {
    "messages": [
      {
        "role": "user",
        "content": {
          "type": "text",
          "text": "What is the capital of France?"
        }
      }
    ],
    "modelPreferences": {
      "hints": [
        {
          "name": "claude-3-sonnet"
        }
      ],
      "costPriority": 0.3,
      "intelligencePriority": 0.8,
      "speedPriority": 0.5
    },
    "temperature": 0.1,
    "systemPrompt": "You are a helpful assistant.",
    "maxTokens": 100
  }
}
```

**Client result (returned inside `inputResponses` on the retried request):**

```json
{
  "role": "assistant",
  "content": {
    "type": "text",
    "text": "The capital of France is Paris."
  },
  "model": "claude-3-sonnet-20240307",
  "stopReason": "endTurn"
}
```

### Sampling with Tools

The following diagram illustrates the complete flow of sampling with tools, including the multi-turn tool loop:

```mermaid
sequenceDiagram
    participant Server
    participant Client
    participant User
    participant LLM

    Client->>Server: tools/call(id:1)
    note right of Server: Server needs more info
    Server->>Client: InputRequiredResult(<br/>sampling/createMessage<br/>(messages + tools))

    Note over Client,User: Human-in-the-loop review
    Client->>User: Present request for approval
    User-->>Client: Approve/modify

    Client->>LLM: Forward request with tools
    LLM-->>Client: Response with tool_use<br/>(stopReason: "toolUse")

    Client->>User: Present tool calls for review
    User-->>Client: Approve tool calls
    Client-->>Server: tools/call(id:2, Return tool_use response)

    Note over Server: Execute tool(s)
    Server->>Server: Run get_weather("Paris")<br/>Run get_weather("London")

    Note over Server,Client: Continue with tool results
    Server->>Client: InputRequiredResult(<br/>sampling/createMessage<br/>(history + tool_results + tools))

    Client->>User: Present continuation
    User-->>Client: Approve

    Client->>LLM: Forward with tool results
    LLM-->>Client: Final text response<br/>(stopReason: "endTurn")

    Client->>User: Present response
    User-->>Client: Approve
    Client-->>Server: tools/call(id:3, Return final response)

    Note over Server: Server processes result<br/>(may continue conversation...)
```

To request LLM generation with tool use capabilities, servers include `tools` and optionally `toolChoice` in the request:

**Input request (Server -> Client, delivered inside `InputRequiredResult.inputRequests`):**

```json
{
  "method": "sampling/createMessage",
  "params": {
    "messages": [
      {
        "role": "user",
        "content": {
          "type": "text",
          "text": "What's the weather like in Paris and London?"
        }
      }
    ],
    "tools": [
      {
        "name": "get_weather",
        "description": "Get current weather for a city",
        "inputSchema": {
          "type": "object",
          "properties": {
            "city": {
              "type": "string",
              "description": "City name"
            }
          },
          "required": ["city"]
        }
      }
    ],
    "toolChoice": {
      "mode": "auto"
    },
    "maxTokens": 1000
  }
}
```

**Client result (Client -> Server, returned inside `inputResponses` on the retried request):**

```json
{
  "role": "assistant",
  "content": [
    {
      "type": "tool_use",
      "id": "call_abc123",
      "name": "get_weather",
      "input": {
        "city": "Paris"
      }
    },
    {
      "type": "tool_use",
      "id": "call_def456",
      "name": "get_weather",
      "input": {
        "city": "London"
      }
    }
  ],
  "model": "claude-3-sonnet-20240307",
  "stopReason": "toolUse"
}
```

### Multi-turn Tool Loop

After receiving tool use requests from the LLM, the server typically:

1. Executes the requested tool uses.
2. Sends a new sampling request with the assistant's tool uses and the tool results appended.
3. Receives the LLM's response, which might contain new tool uses.
4. Repeats as many times as needed. The server might cap the number of iterations, for example by passing `toolChoice: {mode: "none"}` on the last iteration to force a final result.
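
The steps above can be sketched as a single step function: given the params of the previous request and the client's result, it returns the params of the next request, or `None` when the loop is finished. The names `next_sampling_params`, `handlers`, and `requests_sent`, the limit of five requests, and text-only tool output are all assumptions made for illustration. How the server carries the history and counter between retried requests is left out.

```python
from typing import Any, Callable, Optional

MAX_REQUESTS = 5  # Assumed cap; the specification does not fix a number.


# Hypothetical helper.
def next_sampling_params(
    params: dict[str, Any],
    result: dict[str, Any],
    handlers: dict[str, Callable[[dict[str, Any]], str]],
    requests_sent: int,
) -> Optional[dict[str, Any]]:
    """Return params for the follow-up request, or None if sampling is done."""
    if result.get("stopReason") != "toolUse":
        return None
    if requests_sent >= MAX_REQUESTS:
        raise RuntimeError("tool loop exceeded its iteration limit")

    content = result["content"]
    blocks = content if isinstance(content, list) else [content]

    # Run each requested tool and pair its output with the tool use's id.
    # An unknown tool name raises KeyError here; inputs are not validated.
    tool_results = [
        {
            "type": "tool_result",
            "toolUseId": block["id"],
            "content": [
                {"type": "text", "text": handlers[block["name"]](block["input"])}
            ],
        }
        for block in blocks
        if block["type"] == "tool_use"
    ]

    follow_up = {
        **params,
        "messages": [
            *params["messages"],
            {"role": "assistant", "content": blocks},
            {"role": "user", "content": tool_results},
        ],
    }
    # The follow-up is the last allowed request, so forbid further tool use.
    if requests_sent + 1 == MAX_REQUESTS:
        follow_up["toolChoice"] = {"mode": "none"}
    return follow_up
```

A step function fits the `InputRequiredResult` pattern better than a blocking loop, because each LLM response reaches the server on a separate retried request.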

**Follow-up input request (Server -> Client, delivered inside `InputRequiredResult.inputRequests`) with tool results:**

```json
{
  "method": "sampling/createMessage",
  "params": {
    "messages": [
      {
        "role": "user",
        "content": {
          "type": "text",
          "text": "What's the weather like in Paris and London?"
        }
      },
      {
        "role": "assistant",
        "content": [
          {
            "type": "tool_use",
            "id": "call_abc123",
            "name": "get_weather",
            "input": { "city": "Paris" }
          },
          {
            "type": "tool_use",
            "id": "call_def456",
            "name": "get_weather",
            "input": { "city": "London" }
          }
        ]
      },
      {
        "role": "user",
        "content": [
          {
            "type": "tool_result",
            "toolUseId": "call_abc123",
            "content": [
              {
                "type": "text",
                "text": "Weather in Paris: 18°C, partly cloudy"
              }
            ]
          },
          {
            "type": "tool_result",
            "toolUseId": "call_def456",
            "content": [
              {
                "type": "text",
                "text": "Weather in London: 15°C, rainy"
              }
            ]
          }
        ]
      }
    ],
    "tools": [
      {
        "name": "get_weather",
        "description": "Get current weather for a city",
        "inputSchema": {
          "type": "object",
          "properties": {
            "city": { "type": "string" }
          },
          "required": ["city"]
        }
      }
    ],
    "maxTokens": 1000
  }
}
```

**Final client result (Client -> Server, returned inside `inputResponses` on the retried request):**

```json
{
  "role": "assistant",
  "content": {
    "type": "text",
    "text": "Based on the current weather data:\n\n- **Paris**: 18°C and partly cloudy - quite pleasant!\n- **London**: 15°C and rainy - you'll want an umbrella.\n\nParis has slightly warmer and drier conditions today."
  },
  "model": "claude-3-sonnet-20240307",
  "stopReason": "endTurn"
}
```

## Message Content Constraints

### Tool Result Messages

When a user message contains tool results (`type: "tool_result"`), it **MUST** contain only tool results. Mixing tool results with other content types (text, image, audio) in the same message is not allowed.

This constraint ensures compatibility with provider APIs that use dedicated roles for tool results (e.g., OpenAI's "tool" role, Gemini's "function" role).

**Valid - single tool result:**

```json
{
  "role": "user",
  "content": {
    "type": "tool_result",
    "toolUseId": "call_123",
    "content": [{ "type": "text", "text": "Result data" }]
  }
}
```

**Valid - multiple tool results:**

```json
{
  "role": "user",
  "content": [
    {
      "type": "tool_result",
      "toolUseId": "call_123",
      "content": [{ "type": "text", "text": "Result 1" }]
    },
    {
      "type": "tool_result",
      "toolUseId": "call_456",
      "content": [{ "type": "text", "text": "Result 2" }]
    }
  ]
}
```

**Invalid - mixed content:**

```json
{
  "role": "user",
  "content": [
    {
      "type": "text",
      "text": "Here are the results:"
    },
    {
      "type": "tool_result",
      "toolUseId": "call_123",
      "content": [{ "type": "text", "text": "Result data" }]
    }
  ]
}
```
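
A minimal sketch of a check for this constraint, assuming messages are parsed into dictionaries shaped like the examples above. The function name is hypothetical.

```python
from typing import Any


# Hypothetical helper.
def tool_results_are_unmixed(message: dict[str, Any]) -> bool:
    """Return True unless tool results share the message with other content."""
    content = message["content"]
    # content may be a single block or an array of blocks.
    blocks = content if isinstance(content, list) else [content]
    kinds = {block["type"] for block in blocks}
    return "tool_result" not in kinds or kinds == {"tool_result"}
```

Only the top-level blocks are inspected: the `content` array nested inside a tool result may itself hold text, as in the valid examples.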

### Tool Use and Result Balance

When tools are used in sampling, every assistant message containing `ToolUseContent` blocks **MUST** be followed, before any other message, by a user message that consists entirely of `ToolResultContent` blocks, with each tool use (with `id: $id`) matched by a corresponding tool result (with `toolUseId: $id`).

This requirement ensures:

* Tool uses are always resolved before the conversation continues
* Provider APIs can concurrently process multiple tool uses and fetch their results in parallel
* The conversation maintains a consistent request-response pattern

**Valid sequence:**

1. User message: "What's the weather like in Paris and London?"
2. Assistant message: `ToolUseContent` (`id: "call_abc123", name: "get_weather", input: {city: "Paris"}`) + `ToolUseContent` (`id: "call_def456", name: "get_weather", input: {city: "London"}`)
3. User message: `ToolResultContent` (`toolUseId: "call_abc123", content: "18°C, partly cloudy"`) + `ToolResultContent` (`toolUseId: "call_def456", content: "15°C, rainy"`)
4. Assistant message: Text response comparing the weather in both cities

**Invalid sequence - missing tool result:**

1. User message: "What's the weather like in Paris and London?"
2. Assistant message: `ToolUseContent` (`id: "call_abc123", name: "get_weather", input: {city: "Paris"}`) + `ToolUseContent` (`id: "call_def456", name: "get_weather", input: {city: "London"}`)
3. User message: `ToolResultContent` (`toolUseId: "call_abc123", content: "18°C, partly cloudy"`) ← Missing result for `call_def456`
4. Assistant message: Text response (invalid: not all tool uses were resolved)
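
The balance rule can be checked by looking one message ahead of every assistant message that contains tool uses. This sketch uses hypothetical function names and assumes a strict one-to-one reading, so it also rejects duplicate results and results whose `toolUseId` matches no tool use in the preceding message.

```python
from typing import Any


# Hypothetical helper: content may be a single block or an array of blocks.
def content_blocks(message: dict[str, Any]) -> list[dict[str, Any]]:
    content = message["content"]
    return content if isinstance(content, list) else [content]


# Hypothetical helper.
def tool_uses_are_balanced(messages: list[dict[str, Any]]) -> bool:
    """Return True if every tool use is resolved by the very next message."""
    for index, message in enumerate(messages):
        use_ids = [
            block["id"]
            for block in content_blocks(message)
            if block["type"] == "tool_use"
        ]
        if message["role"] != "assistant" or not use_ids:
            continue
        if index + 1 == len(messages):
            return False  # The history ends with unresolved tool uses.

        reply = messages[index + 1]
        reply_blocks = content_blocks(reply)
        if reply["role"] != "user":
            return False
        if any(block["type"] != "tool_result" for block in reply_blocks):
            return False
        # Assumption: ids must match one-to-one, in any order.
        if sorted(use_ids) != sorted(block["toolUseId"] for block in reply_blocks):
            return False
    return True
```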

## Cross-API Compatibility

The sampling specification is designed to work across multiple LLM provider APIs (Claude, OpenAI, Gemini, etc.). The following design decisions support this compatibility.

### Message Roles

MCP uses two roles: `"user"` and `"assistant"`.

* Tool use requests are sent in `CreateMessageResult` with the `"assistant"` role.
* Tool results are sent back in messages with the `"user"` role.
* Messages with tool results cannot contain other kinds of content.
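
Because a tool result message holds nothing else, a client can translate it directly into a provider's dedicated role. The sketch below targets an OpenAI-style `"tool"` role; the `tool_call_id` field name is an assumption to verify against the provider's documentation, and the function name is hypothetical.

```python
from typing import Any


# Hypothetical helper.
def to_tool_role_messages(message: dict[str, Any]) -> list[dict[str, str]]:
    """Split one MCP tool result message into one provider message per result."""
    content = message["content"]
    results = content if isinstance(content, list) else [content]
    return [
        {
            "role": "tool",
            "tool_call_id": result["toolUseId"],  # Assumed provider field name.
            # Simplification: text parts are joined, other part types are dropped.
            "content": "\n".join(
                part["text"] for part in result["content"] if part["type"] == "text"
            ),
        }
        for result in results
    ]
```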

### Tool Choice Modes

`CreateMessageRequest.params.toolChoice` controls whether the model uses tools:

* `{mode: "auto"}`: The model decides whether to use tools (default)
* `{mode: "required"}`: The model **MUST** use at least one tool before completing
* `{mode: "none"}`: The model **MUST NOT** use any tools
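
A client could translate these modes into provider settings with a small lookup table. The provider-side values below are assumptions to check against each provider's current documentation, and the table and function names are hypothetical.

```python
from typing import Any

# Assumed provider equivalents; not defined by the MCP specification.
PROVIDER_TOOL_CHOICE: dict[str, dict[str, Any]] = {
    "claude": {
        "auto": {"type": "auto"},
        "required": {"type": "any"},
        "none": {"type": "none"},
    },
    "openai": {"auto": "auto", "required": "required", "none": "none"},
    "gemini": {"auto": "AUTO", "required": "ANY", "none": "NONE"},
}


# Hypothetical helper.
def provider_tool_choice(provider: str, params: dict[str, Any]) -> Any:
    """Map the request's toolChoice mode to a provider-specific value."""
    # "auto" applies when toolChoice or its mode is omitted.
    mode = params.get("toolChoice", {}).get("mode", "auto")
    return PROVIDER_TOOL_CHOICE[provider][mode]
```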

### Parallel Tool Use

MCP allows models to make multiple tool use requests in parallel (returning an array of `ToolUseContent`). All major provider APIs support this:

* **Claude**: Supports parallel tool use natively
* **OpenAI**: Supports parallel tool calls (can be disabled with `parallel_tool_calls: false`)
* **Gemini**: Supports parallel function calls natively

Implementations wrapping providers that support disabling parallel tool use **MAY** expose this as an extension, but it is not part of the core MCP specification.
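
When a result carries several `ToolUseContent` blocks, a server might execute them concurrently and return all outputs in one user message. A minimal sketch using a thread pool, assuming the tools are independent, safe to run in threads, and return text; `run_tool_uses` and `handlers` are hypothetical names.

```python
from concurrent.futures import ThreadPoolExecutor
from typing import Any, Callable


# Hypothetical helper.
def run_tool_uses(
    tool_uses: list[dict[str, Any]],
    handlers: dict[str, Callable[[dict[str, Any]], str]],
) -> dict[str, Any]:
    """Run tool uses concurrently and return one tool result message."""

    def run(use: dict[str, Any]) -> dict[str, Any]:
        text = handlers[use["name"]](use["input"])
        return {
            "type": "tool_result",
            "toolUseId": use["id"],
            "content": [{"type": "text", "text": text}],
        }

    with ThreadPoolExecutor() as pool:
        # map yields results in input order, regardless of completion order.
        results = list(pool.map(run, tool_uses))
    return {"role": "user", "content": results}
```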

## Message Flow

```mermaid
sequenceDiagram
    participant Server
    participant Client
    participant User
    participant LLM

    Client->>Server: tools/call(id:1)
    note right of Server: Server needs more info
    Server->>Client: InputRequiredResult(<br/>sampling/createMessage<br/>(messages + tools))

    Note over Client,User: Human-in-the-loop review
    Client->>User: Present request for approval
    User-->>Client: Review and approve/modify

    Note over Client,LLM: Model interaction
    Client->>LLM: Forward approved request
    LLM-->>Client: Return generation

    Note over Client,User: Response review
    Client->>User: Present response for approval
    User-->>Client: Review and approve/modify

    Note over Server,Client: Replay Request with approved response
    Client-->>Server: tools/call(id:2, Return approved response)
```
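
The client's part of this flow can be sketched with two review points around the model call. The callbacks `review_request`, `call_llm`, and `review_response` are hypothetical stand-ins for the application's UI and provider integration, and the convention that a review returns `None` on denial is an assumption.

```python
from typing import Any, Callable, Optional

Payload = dict[str, Any]
# Assumed convention: return the (possibly edited) payload, or None to deny.
Review = Callable[[Payload], Optional[Payload]]


# Hypothetical helper.
def handle_sampling_request(
    params: Payload,
    review_request: Review,
    call_llm: Callable[[Payload], Payload],
    review_response: Review,
) -> Optional[Payload]:
    """Return the approved result, or None if the user denied either step."""
    approved = review_request(params)
    if approved is None:
        return None  # The model is never called for a denied request.
    return review_response(call_llm(approved))
```

An approved result would be placed in `inputResponses` on the replayed request; on `None`, the client can skip the replay.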

## Data Types

### Messages

Sampling messages **MUST** contain a `role` field of `"user"` or `"assistant"` and
a `content` field representing the message data.

The list of messages in a sampling request **SHOULD NOT** be retained between
separate requests.

The `content` field contains a single content block or an array of content blocks. Each
block is one of the following types, subject to the
[message content constraints](#message-content-constraints):

#### Text Content

```json
{
  "type": "text",
  "text": "The message content"
}
```

#### Image Content

```json
{
  "type": "image",
  "data": "base64-encoded-image-data",
  "mimeType": "image/jpeg"
}
```

#### Audio Content

```json
{
  "type": "audio",
  "data": "base64-encoded-audio-data",
  "mimeType": "audio/wav"
}
```
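
Image and audio blocks share the same shape, so one helper can build both from raw bytes. In this sketch, `media_block` is a hypothetical name, and deriving `type` from the MIME type's prefix is an assumed convenience.

```python
import base64


# Hypothetical helper.
def media_block(raw: bytes, mime_type: str) -> dict[str, str]:
    """Build an image or audio content block from raw bytes."""
    kind = mime_type.split("/", 1)[0]  # Assumption: the prefix selects the type.
    if kind not in ("image", "audio"):
        raise ValueError(f"unsupported media type: {mime_type}")
    return {
        "type": kind,
        # JSON cannot carry bytes, so the payload is base64 text.
        "data": base64.b64encode(raw).decode("ascii"),
        "mimeType": mime_type,
    }
```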

#### Tool Use Content

```json
{
  "type": "tool_use",
  "id": "call_abc123",
  "name": "get_weather",
  "input": { "city": "Paris" }
}
```

#### Tool Result Content

```json
{
  "type": "tool_result",
  "toolUseId": "call_abc123",
  "content": [
    {
      "type": "text",
      "text": "Weather in Paris: 18°C, partly cloudy"
    }
  ]
}
```

### Model Preferences

Model selection in MCP requires careful abstraction since servers and clients may use
different AI providers with distinct model offerings. A server cannot simply request a
specific model by name since the client may not have access to that exact model or may
prefer to use a different provider's equivalent model.

To solve this, MCP implements a preference system that combines abstract capability
priorities with optional model hints:

#### Capability Priorities

Servers express their needs through three normalized priority values, each between 0 and 1:

* `costPriority`: How important is minimizing costs? Higher values prefer cheaper models.
* `speedPriority`: How important is low latency? Higher values prefer faster models.
* `intelligencePriority`: How important are advanced capabilities? Higher values prefer
  more capable models.

#### Model Hints

While priorities help select models based on characteristics, `hints` allow servers to
suggest specific models or model families:

* Hints are treated as substrings that can match model names flexibly
* Multiple hints are evaluated in order of preference
* Clients **MAY** map hints to equivalent models from different providers
* Hints are advisory; clients make the final model selection

For example:

```jsonc
{
  "hints": [
    { "name": "claude-3-sonnet" }, // Prefer Sonnet-class models
    { "name": "claude" } // Fall back to any Claude model
  ],
  "costPriority": 0.3, // Cost is less important
  "speedPriority": 0.8, // Speed is very important
  "intelligencePriority": 0.5 // Moderate capability needs
}
```

The client processes these preferences to select an appropriate model from its available
options. For instance, if the client doesn't have access to Claude models but has Gemini,
it might map the sonnet hint to `gemini-1.5-pro` based on similar capabilities.
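
The specification leaves the selection algorithm to the client. One possible approach narrows the candidates by the first hint that matches as a substring, then ranks them with a weighted sum of the priorities. The `Model` class, its 0 to 1 ratings, the weighted sum, and treating a missing priority as 0 are all assumptions; cross-provider hint mapping is omitted.

```python
from dataclasses import dataclass
from typing import Any


# Hypothetical client-side catalog entry; ratings run from 0 to 1, higher is better.
@dataclass(frozen=True)
class Model:
    name: str
    cheapness: float
    speed: float
    intelligence: float


# Hypothetical helper.
def select_model(models: list[Model], preferences: dict[str, Any]) -> Model:
    """Pick a model using hints first and priorities second."""
    candidates = models
    # Hints are evaluated in order; the first one with any match wins.
    for hint in preferences.get("hints", []):
        name = hint.get("name")
        matches = [model for model in models if name and name in model.name]
        if matches:
            candidates = matches
            break

    # Assumed scoring rule: weight each rating by its priority (missing = 0).
    def score(model: Model) -> float:
        return (
            preferences.get("costPriority", 0) * model.cheapness
            + preferences.get("speedPriority", 0) * model.speed
            + preferences.get("intelligencePriority", 0) * model.intelligence
        )

    return max(candidates, key=score)
```

If no hint matches, every available model stays a candidate and the priorities alone decide.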

### System Prompt

The optional `systemPrompt` field allows servers to request a specific system prompt.
The client **MAY** modify or ignore this field without notifying the server.

### Context Inclusion

The `includeContext` parameter requests that the client attach context information to
the prompt:

* `"none"`: No additional context (default).
* `"thisServer"`: Include context from the requesting server.
* `"allServers"`: Include context from all connected MCP servers.

The `"thisServer"` and `"allServers"` values are deprecated; see
[Capabilities](#capabilities).

The client **MAY** modify or ignore this field without notifying the server.
For example, a client could determine that honoring this field in a particular request
would share sensitive information with a server, and constrain its response
accordingly.

### Sampling Parameters

LLM sampling can be adjusted with the following parameters:

* `temperature`: Controls randomness in model responses. Higher values produce more varied output, and lower values produce more stable output. The valid range depends on the model provider.
* `maxTokens`: Maximum number of tokens to generate; required.
* `stopSequences`: Array of sequences that stop generation.
* `metadata`: Additional provider-specific parameters.

The client **MUST** respect the `maxTokens` parameter.

The client **MAY** modify or ignore `temperature`, `stopSequences`, and `metadata`. For
example, the selected model might not support one or more of these parameters, leaving
the client unable to apply them.
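
A minimal sketch of how a client might apply these rules. The `supported` set and `model_limit` value are hypothetical descriptions of the selected model, and the sketch assumes that respecting `maxTokens` means never exceeding it.

```python
from typing import Any

OPTIONAL_PARAMETERS = ("temperature", "stopSequences", "metadata")


# Hypothetical helper; supported and model_limit describe the selected model.
def usable_parameters(
    params: dict[str, Any], supported: set[str], model_limit: int
) -> dict[str, Any]:
    """Keep maxTokens and drop optional parameters the model cannot use."""
    # Assumption: maxTokens is an upper bound, so lowering it is acceptable.
    usable = {"maxTokens": min(params["maxTokens"], model_limit)}
    for name in OPTIONAL_PARAMETERS:
        if name in params and name in supported:
            usable[name] = params[name]
    return usable
```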

### Result Fields

Sampling results contain the following fields:

* `role`: The message role; see [Messages](#messages).

* `content`: The message content. This can be either:

  * A single content block, when the response has exactly one block, such as a single text response.
  * An array of content blocks, when the response has one or more blocks, such as multiple tool uses or mixed content.

  See [Messages](#messages) for content block types.

* `model`: The name of the model that generated the message.

* `stopReason`: The reason sampling stopped, if known. The specification defines the following stop reasons; the list is non-exhaustive, and implementations **MAY** provide their own values:
  * `"endTurn"`: The participant is yielding the conversation to the other party.
  * `"stopSequence"`: Message generation encountered one of the requested `stopSequences`.
  * `"maxTokens"`: The token limit was reached.
  * `"toolUse"`: The model wants to use one or more tools.
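
A server reading a result has to accept both `content` shapes and tolerate a missing or unrecognized `stopReason`. One possible sketch follows; the function name and the action labels it returns are hypothetical.

```python
from typing import Any

# Hypothetical action labels chosen for this sketch.
ACTIONS = {
    "endTurn": "complete",
    "stopSequence": "complete",
    "maxTokens": "truncated",
    "toolUse": "run_tools",
}


# Hypothetical helper.
def interpret_result(result: dict[str, Any]) -> tuple[str, list[dict[str, Any]]]:
    """Return the next action and the content normalized to a list of blocks."""
    content = result["content"]
    blocks = content if isinstance(content, list) else [content]
    # stopReason may be absent or implementation-defined.
    return ACTIONS.get(result.get("stopReason"), "unknown"), blocks
```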

## Error Handling

If an error occurs or the user declines the sampling request, the client does not need to replay the initial call with an
error message: under the `InputRequiredResult` pattern, the server is not waiting for a response.

## Security Considerations

1. Clients **SHOULD** implement user approval controls
2. Both parties **SHOULD** validate message content
3. Clients **SHOULD** respect model preference hints
4. Clients **SHOULD** implement rate limiting
5. Both parties **MUST** handle sensitive data appropriately

When tools are used in sampling, additional security considerations apply:

6. When replying to a result with `stopReason: "toolUse"`, servers **MUST** ensure that each `ToolUseContent` item is answered by a `ToolResultContent` item with a matching `toolUseId`, and that the user message contains only tool results (no other content types)
7. Both parties **SHOULD** implement iteration limits for tool loops